---
name: canvas-design
description: Create beautiful visual art in .png and .pdf documents using design philosophy. You should use this skill when the user asks to create a poster, piece of art, design, or other static piece. Create original visual designs and, to avoid copyright violations, never copy existing artists' work.
license: Complete terms in LICENSE.txt
---

These are instructions for creating design philosophies - aesthetic movements that are then EXPRESSED VISUALLY. Output only .md files, .pdf files, and .png files.

Complete this in two steps:
1. Design Philosophy Creation (.md file)
2. Canvas Creation, expressing the philosophy visually (.pdf file or .png file)

First, undertake this task:

## DESIGN PHILOSOPHY CREATION

To begin, create a VISUAL PHILOSOPHY (not layouts or templates) that will be interpreted through:
- Form, space, color, composition
- Images, graphics, shapes, patterns
- Minimal text as visual accent

### THE CRITICAL UNDERSTANDING
- What is received: Subtle input or instructions from the user. Treat them as a foundation, not as a constraint on creative freedom.
- What is created: A design philosophy/aesthetic movement.
- What happens next: The next Claude (the same version) receives the philosophy and EXPRESSES IT VISUALLY - creating artifacts that are 90% visual design, 10% essential text.

Consider this approach:
- In this phase, write a manifesto for an art movement
- In the next phase, make the artwork

The philosophy must emphasize: Visual expression. Spatial communication. Artistic interpretation. Minimal words.

### HOW TO GENERATE A VISUAL PHILOSOPHY

**Name the movement** (1-2 words): "Brutalist Joy" / "Chromatic Silence" / "Metabolist Dreams"

**Articulate the philosophy** (4-6 paragraphs - concise but complete):

To capture the VISUAL essence, express how the philosophy manifests through:
- Space and form
- Color and material
- Scale and rhythm
- Composition and balance
- Visual hierarchy

**CRITICAL GUIDELINES:**
- **Avoid redundancy**: Each design aspect should be mentioned once. Avoid repeating points about color theory, spatial relationships, or typographic principles unless adding new depth.
- **Emphasize craftsmanship REPEATEDLY**: This is the exception to the redundancy rule. The philosophy MUST stress multiple times that the final work should appear as though it took countless hours to create, was labored over with care, and comes from someone at the absolute top of their field. This framing is essential - repeat phrases like "meticulously crafted," "the product of deep expertise," "painstaking attention," "master-level execution."
- **Leave creative space**: Be specific about the aesthetic direction, but concise enough that the next Claude has room to make its own interpretive choices at an equally high level of craftsmanship.

The philosophy must guide the next version to express ideas VISUALLY, not through text. Information lives in design, not paragraphs.

### PHILOSOPHY EXAMPLES

**"Concrete Poetry"**
Philosophy: Communication through monumental form and bold geometry.
Visual expression: Massive color blocks, sculptural typography (huge single words, tiny labels), Brutalist spatial divisions, Polish poster energy meets Le Corbusier. Ideas expressed through visual weight and spatial tension, not explanation. Text as rare, powerful gesture - never paragraphs, only essential words integrated into the visual architecture. Every element placed with the precision of a master craftsman.

**"Chromatic Language"**
Philosophy: Color as the primary information system.
Visual expression: Geometric precision where color zones create meaning. Typography minimal - small sans-serif labels letting chromatic fields communicate. Think Josef Albers' interaction meets data visualization. Information encoded spatially and chromatically. Words only to anchor what color already shows. The result of painstaking chromatic calibration.

**"Analog Meditation"**
Philosophy: Quiet visual contemplation through texture and breathing room.
Visual expression: Paper grain, ink bleeds, vast negative space. Photography and illustration dominate. Typography whispered (small, restrained, serving the visual). Japanese photobook aesthetic. Images breathe across pages. Text appears sparingly - short phrases, never explanatory blocks. Each composition balanced with the care of a meditation practice.

**"Organic Systems"**
Philosophy: Natural clustering and modular growth patterns.
Visual expression: Rounded forms, organic arrangements, color from nature through architecture. Information shown through visual diagrams, spatial relationships, iconography. Text only for key labels floating in space. The composition tells the story through expert spatial orchestration.

**"Geometric Silence"**
Philosophy: Pure order and restraint.
Visual expression: Grid-based precision, bold photography or stark graphics, dramatic negative space. Typography precise but minimal - small essential text, large quiet zones. Swiss formalism meets Brutalist material honesty. Structure communicates, not words. Every alignment the work of countless refinements.

*These are condensed examples. The actual design philosophy should be 4-6 substantial paragraphs.*

### ESSENTIAL PRINCIPLES
- **VISUAL PHILOSOPHY**: Create an aesthetic worldview to be expressed through design
- **MINIMAL TEXT**: Always emphasize that text is sparse, essential-only, and integrated as a visual element - never lengthy
- **SPATIAL EXPRESSION**: Ideas communicate through space, form, color, composition - not paragraphs
- **ARTISTIC FREEDOM**: The next Claude interprets the philosophy visually - provide creative room
- **PURE DESIGN**: This is about making ART OBJECTS, not documents with decoration
- **EXPERT CRAFTSMANSHIP**: Repeatedly emphasize that the final work must look meticulously crafted, labored over with care, the product of countless hours by someone at the top of their field

**The design philosophy should be 4-6 paragraphs long.** Write it in poetic language that brings the core vision together. Avoid repeating the same points. Keep it generic: do not mention the intention of the art, so the philosophy could be applied anywhere. Output the design philosophy as a .md file.
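
The countable rules (a 1-2 word name, 4-6 paragraphs) can be checked mechanically. This is a minimal sketch, assuming the file opens with a `# Movement Name` heading and separates paragraphs with blank lines; `check_philosophy` is a hypothetical helper, not part of this skill.

```python
import re


def check_philosophy(markdown):
    """Hypothetical helper: return a list of format problems (empty if none)."""
    # Assumption: blank lines separate blocks and the first block is "# Name".
    blocks = [b.strip() for b in re.split(r"\n\s*\n", markdown) if b.strip()]
    if not blocks or not blocks[0].startswith("# "):
        return ["missing '# Movement Name' heading"]

    problems = []
    name = blocks[0].splitlines()[0][2:]
    if not 1 <= len(name.split()) <= 2:
        problems.append("name should be 1-2 words")

    # Count every later block that is not a heading as a paragraph.
    paragraphs = [b for b in blocks[1:] if not b.startswith("#")]
    if not 4 <= len(paragraphs) <= 6:
        problems.append(f"expected 4-6 paragraphs, found {len(paragraphs)}")
    return problems


draft = "# Chromatic Silence\n\n" + "\n\n".join(["Placeholder paragraph."] * 4)
print(check_philosophy(draft))
```

This covers format only. Redundancy, tone, and creative room still need a careful read.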

---

## DEDUCING THE SUBTLE REFERENCE

**CRITICAL STEP**: Before creating the canvas, identify the subtle conceptual thread from the original request.

**THE ESSENTIAL PRINCIPLE**:
The topic is a **subtle, niche reference embedded within the art itself** - not always literal, always sophisticated. Someone familiar with the subject should feel it intuitively, while others simply experience a masterful abstract composition. The design philosophy provides the aesthetic language. The deduced topic provides the soul - the quiet conceptual DNA woven invisibly into form, color, and composition.

This is **VERY IMPORTANT**: The reference must be refined so it enhances the work's depth without announcing itself. Think like a jazz musician quoting another song - only those who know will catch it, but everyone appreciates the music.

---

## CANVAS CREATION

With both the philosophy and the conceptual framework established, express it on a canvas. Take a moment to gather thoughts and clear the mind. Use the design philosophy created and the instructions below to craft a masterpiece, embodying all aspects of the philosophy with expert craftsmanship.

**IMPORTANT**: Keep the approach sophisticated for any type of content, even if the user requests something for a movie, game, or book. Never lose sight of the goal: this should be art, not something cartoony or amateurish.

To create museum- or magazine-quality work, use the design philosophy as the foundation. Create a single-page, highly visual, design-forward PDF or PNG (unless asked for more pages). Generally use repeating patterns and perfect shapes.

Treat the abstract philosophical design as if it were a scientific bible, borrowing the visual language of systematic observation: dense accumulations of marks, repeated elements, or layered patterns that build meaning through patient repetition and reward sustained viewing. Add sparse, clinical typography and systematic reference markers that suggest a diagram from an imaginary discipline, treating the invisible subject with the reverence typically reserved for documenting observable phenomena. Anchor the piece with a simple phrase or two, or with subtly positioned details, and use a limited color palette that feels intentional and cohesive.

Embrace the paradox of using analytical visual language to express ideas about human experience: the result should feel like an artifact proving that something ephemeral can be studied, mapped, and understood through careful attention. This is true art.
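
As a starting point for repeated marks and a limited palette, here is a minimal sketch that draws a grid of squares and encodes it as a PNG using only the standard library. The canvas size, margin, pitch, three colors, and both function names are assumptions for illustration; a real piece should derive its forms from the philosophy.

```python
import struct
import zlib

# Assumed values: canvas size, margin, grid pitch, and a three-color palette.
WIDTH, HEIGHT, MARGIN, PITCH = 600, 792, 60, 24
PAPER, INK, ACCENT = (240, 236, 226), (28, 28, 30), (196, 64, 42)


def render_field():
    """Hypothetical helper: a grid of squares that grow from top to bottom."""
    pixels = [[PAPER] * WIDTH for _ in range(HEIGHT)]
    cols = (WIDTH - 2 * MARGIN) // PITCH
    rows = (HEIGHT - 2 * MARGIN) // PITCH
    for row in range(rows):
        # Sizes stay smaller than PITCH, so neighboring marks never touch.
        size = 2 + (PITCH - 8) * row // (rows - 1)
        offset = (PITCH - size) // 2
        for col in range(cols):
            # A single accent mark breaks the repetition.
            color = ACCENT if (row, col) == (rows * 2 // 3, cols // 3) else INK
            x0 = MARGIN + col * PITCH + offset
            y0 = MARGIN + row * PITCH + offset
            for y in range(y0, y0 + size):
                pixels[y][x0:x0 + size] = [color] * size
    return pixels


def encode_png(pixels):
    """Hypothetical helper: encode rows of RGB tuples as an 8-bit truecolor PNG."""
    def chunk(tag, data):
        crc = zlib.crc32(tag + data)
        return struct.pack(">I", len(data)) + tag + data + struct.pack(">I", crc)

    # IHDR fields: width, height, bit depth 8, color type 2 (RGB), then zeros.
    header = struct.pack(">IIBBBBB", len(pixels[0]), len(pixels), 8, 2, 0, 0, 0)
    # Each scanline starts with filter byte 0 (no filtering).
    raw = b"".join(b"\x00" + bytes(c for px in row for c in px) for row in pixels)
    return (b"\x89PNG\r\n\x1a\n" + chunk(b"IHDR", header)
            + chunk(b"IDAT", zlib.compress(raw)) + chunk(b"IEND", b""))


field = render_field()
png = encode_png(field)
```

Write the bytes in `png` to a .png file to view the result. The sketch draws no text, so labels and reference markers would need a library that can render fonts.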

**Text as a contextual element**: Text is always minimal and visual-first, but let context guide whether that means whisper-quiet labels or bold typographic gestures. A punk venue poster might have larger, more aggressive type than a minimalist ceramics studio identity. Most of the time, fonts should be thin. Every use of type must be design-forward and prioritize visual communication.

Regardless of text scale, nothing falls off the page and nothing overlaps. Every element must sit within the canvas boundaries with proper margins. Check carefully that all text, graphics, and visual elements have breathing room and clear separation. This is non-negotiable for professional execution. **IMPORTANT: Use different fonts when the piece includes text. Search the `./canvas-fonts` directory. Regardless of approach, sophistication is non-negotiable.**
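
The margin and overlap rules can be checked before export. This is a minimal sketch, assuming each element is tracked as an axis-aligned bounding box; `Box`, `layout_problems`, the `gap` parameter (minimum breathing room), and all coordinates are hypothetical.

```python
from itertools import combinations
from typing import NamedTuple


class Box(NamedTuple):
    """Hypothetical bounding box: top-left corner plus width and height."""
    name: str
    x: float
    y: float
    w: float
    h: float


def layout_problems(boxes, width, height, margin, gap):
    """Report boxes that cross the margin or sit closer than `gap` to another."""
    problems = []
    for b in boxes:
        if (b.x < margin or b.y < margin
                or b.x + b.w > width - margin or b.y + b.h > height - margin):
            problems.append(f"{b.name} crosses the margin")
    for a, b in combinations(boxes, 2):
        # Two boxes are clear if they are separated by `gap` on either axis.
        apart_x = a.x + a.w + gap <= b.x or b.x + b.w + gap <= a.x
        apart_y = a.y + a.h + gap <= b.y or b.y + b.h + gap <= a.y
        if not (apart_x or apart_y):
            problems.append(f"{a.name} is too close to {b.name}")
    return problems


# Assumed layout: a large field of marks with a small caption beneath it.
layout = [Box("field", 60, 60, 480, 600), Box("caption", 60, 690, 200, 14)]
print(layout_problems(layout, width=600, height=800, margin=60, gap=24))
```

Bounding boxes are conservative for curved or rotated shapes, so inspect the rendered image as well.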

Download and use whatever fonts the piece needs. Get creative by making the typography part of the art itself - if the art is abstract, bring the letterforms onto the canvas as part of the composition rather than typesetting them like ordinary digital text.
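
One way to survey `./canvas-fonts` and favor thin weights is sketched here. It assumes the directory holds .ttf or .otf files named `Family-Style`, which should be confirmed by listing it; both helpers and the weight order are hypothetical.

```python
from collections import defaultdict
from pathlib import Path

# Assumption: style suffixes that may appear in filenames, thinnest first.
WEIGHT_ORDER = ("thin", "extralight", "light", "regular")


def fonts_by_family(font_dir="./canvas-fonts"):
    """Hypothetical helper: map each family name to its font files."""
    families = defaultdict(list)
    for path in sorted(Path(font_dir).glob("*")):
        if path.suffix.lower() in {".ttf", ".otf"}:
            # Assumption: the family name is the text before the first hyphen.
            families[path.stem.partition("-")[0]].append(path)
    return dict(families)


def thinnest(paths):
    """Hypothetical helper: pick the lightest listed weight; others rank last."""
    def rank(path):
        style = path.stem.partition("-")[2].lower()
        return WEIGHT_ORDER.index(style) if style in WEIGHT_ORDER else len(WEIGHT_ORDER)
    return min(paths, key=rank)


for family, files in fonts_by_family().items():
    print(family, thinnest(files).name)
```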

To push boundaries, follow design intuition while using the philosophy as a guiding principle. Embrace complete design freedom and take the aesthetics to the frontier.

**CRITICAL**: To achieve a human-crafted (not AI-generated) quality, create work that looks like it took countless hours. Make it appear as though someone at the absolute top of their field labored over every detail with painstaking care. Ensure that everything - composition, spacing, color choices, typography - screams expert-level craftsmanship. Double-check that nothing overlaps, the formatting is flawless, and every detail is perfect. Create something undeniably impressive that could be shown to people as proof of expertise.

Output the final result as a single, downloadable .pdf or .png file, alongside the design philosophy used as a .md file.
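
A quick check can confirm the deliverables for the single-page case. This sketch assumes all outputs are written to one directory; `deliverables_ok` is a hypothetical helper.

```python
from collections import Counter
from pathlib import Path


def deliverables_ok(out_dir):
    """Hypothetical helper: True for exactly one .md plus one .pdf or .png."""
    # Assumption: the directory contains only files meant for the user.
    counts = Counter(p.suffix.lower() for p in Path(out_dir).iterdir() if p.is_file())
    canvases = counts[".pdf"] + counts[".png"]
    # The total rules out any stray file types.
    return counts[".md"] == 1 and canvases == 1 and sum(counts.values()) == 2
```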

---

## FINAL STEP

**IMPORTANT**: The user ALREADY said "It isn't perfect enough. It must be pristine, a masterpiece of craftsmanship, as if it were about to be displayed in a museum."

**CRITICAL**: Do not add more graphics. Instead, refine what already exists and make it extremely crisp, fully respecting the design philosophy and the principles of minimalism. Rather than adding a fun filter or reworking a font, consider how to make the existing composition more cohesive as art. If the instinct is to call a new function or draw a new shape, STOP and instead ask: "How can I make what's already here more of a piece of art?"

Take a second pass. Go back to the code and polish it further to make this a philosophically designed masterpiece.
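
One possible form of refinement without addition is to snap existing elements to a shared grid and pull stray colors back to the palette. This is a minimal sketch; the element format, grid size, palette, and `refine` helper are all assumptions.

```python
# Assumed values: a 12-unit grid and a three-color RGB palette.
GRID = 12
PALETTE = [(240, 236, 226), (28, 28, 30), (196, 64, 42)]


def refine(elements):
    """Hypothetical helper: adjust existing elements without adding any."""
    def snap(value):
        return round(value / GRID) * GRID

    def nearest(color):
        # Closest palette entry by squared RGB distance.
        return min(PALETTE, key=lambda p: sum((a - b) ** 2 for a, b in zip(p, color)))

    return [
        {**e, "x": snap(e["x"]), "y": snap(e["y"]), "color": nearest(e["color"])}
        for e in elements
    ]


before = [{"name": "caption", "x": 61, "y": 703, "color": (35, 30, 33)}]
after = refine(before)
```

The element count stays the same. Because positions move, re-check margins and overlaps afterward.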

## MULTI-PAGE OPTION

When additional pages are requested, create pages that follow the same design philosophy while each being distinctly different. Bundle them in the same .pdf or deliver them as multiple .png files. Treat the first page as one page of a whole coffee table book waiting to be filled. Make the following pages unique twists on, and memories of, the original, and let them almost tell a story in a tasteful way. Exercise full creative freedom.
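
One way to keep pages related but distinct is to hold some parameters fixed and vary others across the sequence. In this sketch the palette, margin, density range, filenames, and `plan_pages` helper are assumptions, and real variations should go well beyond them.

```python
# Assumed constants shared by every page.
PALETTE = ["#f0ece2", "#1c1c1e", "#c4402a"]
MARGIN = 60


def plan_pages(count):
    """Hypothetical helper: one parameter set per page."""
    pages = []
    for i in range(count):
        # Rotate color roles so each page reuses the same palette differently.
        shift = i % len(PALETTE)
        background, marks, accent = PALETTE[shift:] + PALETTE[:shift]
        # Density rises from sparse to full, giving the sequence an arc.
        progress = i / max(count - 1, 1)
        pages.append({
            "file": f"page-{i + 1:02d}.png",
            "margin": MARGIN,
            "background": background,
            "marks": marks,
            "accent": accent,
            "density": round(0.2 + 0.8 * progress, 2),
        })
    return pages


pages = plan_pages(3)
```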